8 min read

Capability trends: What agents can do

Trend 2: Single agents evolve into coordinated teams

We predict that organizations in 2026 will be able to harness multiple agents acting together to handle task complexity that was difficult to imagine just a year ago.

This ability will require new skills in task decomposition, agent specialization, and coordination protocols. It will also require development environments that show the status of multiple concurrent agent sessions, and version control workflows that can handle simultaneous agent-generated contributions.
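One small piece of such a workflow might be noticing when concurrent sessions touch the same files before their work is merged. Here is a minimal sketch of that check, assuming each session reports its status and the files it has changed. The `Session` record, the `overlapping_edits` helper, and the file names are all hypothetical.

```python
from dataclasses import dataclass
from itertools import combinations


@dataclass(frozen=True)
class Session:
    """Hypothetical record of one concurrent agent session."""
    name: str
    status: str            # assumed values: "running", "done"
    files: frozenset[str]  # paths this session has changed


def overlapping_edits(sessions: list[Session]) -> dict[tuple[str, str], list[str]]:
    """Map each pair of sessions to the files both of them changed."""
    overlaps = {}
    for a, b in combinations(sessions, 2):
        shared = a.files & b.files
        if shared:
            overlaps[(a.name, b.name)] = sorted(shared)
    return overlaps


# Illustrative data only.
sessions = [
    Session("impl", "running", frozenset({"api.py", "models.py"})),
    Session("tests", "done", frozenset({"test_api.py"})),
    Session("docs", "done", frozenset({"README.md", "api.py"})),
]

for session in sessions:
    print(f"{session.name}: {session.status}")
print(overlapping_edits(sessions))  # {('impl', 'docs'): ['api.py']}
```

A file-level overlap is only a warning sign: two edits to the same file may merge cleanly, and edits to different files can still conflict in behavior.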

Coding agent architectures: From single agents to coordinated teams

Single-agent architecture

  • Flow: Developer → Single agent (one context window, sequential processing, all tasks in one thread) → Task 1 → Task 2 → Task 3 → Output
  • Characteristics: Linear task execution; single perspective; context limits scope; minutes to hours

Multi-agent hierarchical architecture

  • Flow: Developer → Orchestrator agent (task decomposition, work distribution, result synthesis, quality control) → Specialist A (architecture and design), Specialist B (implementation and coding), Specialist C (testing and validation), Specialist D (review and docs) → Contexts 1-4 → Integrated output
  • Characteristics: Parallel task execution; diverse perspectives; multiple context windows; hours to days/weeks

Performance impact

| Single agent                    | Multi-agent teams            |
|---------------------------------|------------------------------|
| Sequential bottlenecks          | Parallel processing          |
| Single perspective, blind spots | Diverse views catch issues   |
| Context window limits scope     | Distributed context capacity |
| General-purpose reasoning       | Role-specific specialties    |
| Minutes-to-hours tasks          | Days-to-weeks projects       |

Single-agent workflows process tasks sequentially through one context window. Multi-agent architectures use an orchestrator to coordinate specialized agents that work in parallel, each with its own dedicated context, and then to synthesize their results into an integrated output.
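The orchestrator pattern can be sketched as a fan-out followed by a fan-in. This minimal version assumes the four subtasks are independent and uses a thread pool for parallelism. The names `run_specialist`, `orchestrate`, and `Result` are hypothetical, and `run_specialist` is a stub standing in for a real model call.

```python
from concurrent.futures import ThreadPoolExecutor
from dataclasses import dataclass

ROLES = [
    "architecture and design",
    "implementation and coding",
    "testing and validation",
    "review and docs",
]


@dataclass
class Result:
    """Hypothetical container for one specialist's work."""
    role: str
    context: list[str]
    output: str


def run_specialist(role: str, subtask: str) -> Result:
    """Hypothetical stub for a model call."""
    context = [subtask]  # a fresh context, not shared with other specialists
    output = f"completed {subtask}"
    context.append(output)
    return Result(role, context, output)


def orchestrate(goal: str) -> str:
    # Task decomposition: one subtask per role (assumed independent).
    subtasks = [f"{role} for {goal}" for role in ROLES]

    # Work distribution: map() runs calls concurrently and keeps input order.
    with ThreadPoolExecutor(max_workers=len(ROLES)) as pool:
        results = list(pool.map(run_specialist, ROLES, subtasks))

    # Quality control: a placeholder check that rejects empty outputs.
    empty = [r.role for r in results if not r.output]
    if empty:
        raise RuntimeError(f"no output from: {empty}")

    # Result synthesis: only the outputs are merged, not the full contexts.
    return "\n".join(r.output for r in results)


print(orchestrate("login page"))
```

Merging only the outputs keeps the orchestrator's own context small. In practice some subtasks depend on others (tests usually need an implementation), so a real orchestrator would likely also have to order or stage the work.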

Prediction

  • Multi-agent systems replace single-agent workflows: Organizations adopt multi-agent workflows that maximize performance gains through parallel reasoning across separate context windows.
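As a rough way to reason about those gains, Amdahl's law from parallel computing can be borrowed by analogy. Assume a fraction $p$ of the work can be split evenly across $n$ agents, the remainder (such as decomposition and synthesis) stays sequential, and coordination adds no overhead. The symbols and numbers here are illustrative assumptions, not measurements.

$$
S(n) = \frac{1}{(1 - p) + p/n}, \qquad \lim_{n \to \infty} S(n) = \frac{1}{1 - p}
$$

With a hypothetical $p = 0.8$ and $n = 4$, the speedup is $S(4) = 1/(0.2 + 0.2) = 2.5$, and no number of agents could push it past $1/0.2 = 5$. Under these assumptions, how well a task decomposes matters as much as how many agents work on it.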

Trend 3: Long-running agents build complete systems

Early agents handled one-shot tasks that took a few minutes at most: fix this bug, write this function, generate this test. By late 2025, increasingly adept AI agents were producing full feature sets over the course of several hours. In 2026, agents will be able to work for days at a time, building entire applications and systems with minimal human intervention, which will focus on strategic oversight at key decision points.

Predictions

  • Task horizons expand from minutes to days or weeks: Agents evolve from handling discrete tasks that complete in minutes to working autonomously for extended periods, building and testing entire applications and systems with periodic human checkpoints.
  • Agents handle the messy reality of software development: Long-running agents plan, iterate, and refine across dozens of work sessions, adapting to discoveries, recovering from failures, and maintaining coherent state throughout complex projects.
  • Economics of software development change: When agents can work autonomously for extended periods, formerly non-viable projects become feasible. Technical debt that accumulated for years because no one had time to address it gets systematically eliminated by agents working through backlogs.
  • Path to market accelerates: Entrepreneurs use agents to go from ideas to deployed applications in days instead of months.
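Working across many sessions implies that progress has to live somewhere other than a single context window. One simple way to do this, sketched below, is to checkpoint state to a JSON file after every step, retry failed tasks, and park repeated failures for a human checkpoint. The state layout, function names, retry limit, and backlog items are hypothetical, and the tasks are assumed to be independent.

```python
import json
import tempfile
from pathlib import Path


def load_state(path: Path, plan: list[str]) -> dict:
    """Resume from the checkpoint if one exists, otherwise start from the plan."""
    if path.exists():
        return json.loads(path.read_text())
    # Hypothetical state layout.
    return {"pending": list(plan), "done": [], "attempts": {}, "needs_human": []}


def save_state(path: Path, state: dict) -> None:
    """Write to a temporary file, then rename it over the checkpoint."""
    tmp = path.with_suffix(".tmp")
    tmp.write_text(json.dumps(state))
    tmp.replace(path)


def run_session(path, plan, do_task, budget, max_attempts=2):
    """Run up to `budget` steps; `max_attempts=2` is an assumed limit."""
    state = load_state(path, plan)
    for _ in range(budget):
        if not state["pending"]:
            break
        task = state["pending"].pop(0)
        try:
            do_task(task)
            state["done"].append(task)
        except RuntimeError:
            attempts = state["attempts"].get(task, 0) + 1
            state["attempts"][task] = attempts
            # Requeue at the back, or hand over to a human after repeated failures.
            queue = "needs_human" if attempts >= max_attempts else "pending"
            state[queue].append(task)
        save_state(path, state)
    return state


failures_left = {"remove-dead-code": 1}


def flaky_task(task: str) -> None:
    """Hypothetical stub for agent work; fails once on one task."""
    if failures_left.get(task, 0) > 0:
        failures_left[task] -= 1
        raise RuntimeError(task)


backlog = ["upgrade-deps", "remove-dead-code", "add-tests"]
with tempfile.TemporaryDirectory() as folder:
    checkpoint = Path(folder) / "state.json"
    first = run_session(checkpoint, backlog, flaky_task, budget=2)
    second = run_session(checkpoint, backlog, flaky_task, budget=2)

print(first["done"])   # ['upgrade-deps']
print(second["done"])  # ['upgrade-deps', 'add-tests', 'remove-dead-code']
```

The second session learns about the first one's progress only from the checkpoint file, so a new session can pick up where an interrupted one stopped.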

Trend 4: Human oversight scales through intelligent collaboration

Perhaps the most valuable capability developments in 2026 will be agents that know when to ask for help, rather than blindly attempting every task, and workflows in which humans step into the loop only when required. The goal isn't to remove humans from the process; it's to make human attention count where it matters most.

Predictions

  • Agentic quality control becomes standard: Organizations use AI agents to review large-scale AI-generated output, analyzing code for security vulnerabilities, architectural consistency, and quality issues that would overwhelm human capacity.
  • Agents learn when to ask for help: Sophisticated agents recognize situations that require human judgment, flagging areas of uncertainty and escalating decisions with potential business impact.
  • Human oversight shifts from reviewing everything to reviewing what matters: Teams maintain quality and velocity simultaneously by building intelligent systems that handle routine verification while escalating genuinely novel situations, boundary cases, and strategic decisions for human input.
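These predictions amount to a routing policy: verify routine work automatically and escalate the rest. A minimal sketch of one such policy follows. The `Change` fields, the route names, and the 0.8 confidence threshold are assumptions made for illustration, not a recommended configuration.

```python
from dataclasses import dataclass


@dataclass(frozen=True)
class Change:
    """Hypothetical summary of an agent-generated change."""
    title: str
    checks_passed: bool    # automated tests plus security and quality review
    confidence: float      # agent's own estimate, from 0.0 to 1.0
    business_impact: bool
    novel: bool            # no precedent, or a boundary case


def route(change: Change, min_confidence: float = 0.8) -> str:
    """Pick who handles the change next; 0.8 is an assumed threshold."""
    if not change.checks_passed:
        # Routine verification failed, so the agent fixes it first.
        return "rework"
    if change.business_impact or change.novel or change.confidence < min_confidence:
        # Passing checks is not enough when judgment is required.
        return "human review"
    return "auto-approve"


# Illustrative data only.
changes = [
    Change("rename variable", True, 0.95, False, False),
    Change("alter pricing rule", True, 0.95, True, False),
    Change("new parser", False, 0.60, False, True),
]

for change in changes:
    print(f"{change.title}: {route(change)}")
```

Business impact and novelty trigger review regardless of confidence, because a self-reported score may be poorly calibrated and should not be the only gate.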

The collaboration paradox

Anthropic's internal research reveals an important pattern: while engineers report using AI in roughly 60% of their work and achieving significant productivity gains, they also report being able to "fully delegate" only a small fraction of their tasks. The apparent contradiction resolves once you separate using AI on a task from handing the task off: effective AI collaboration requires active human participation.

Engineers describe developing intuitions for AI delegation over time. These intuitions are shifting quickly as models improve, but historically engineers have tended to delegate tasks that are easily verifiable (where they "can relatively easily sniff-check on correctness") or low-stakes, like quick scripts to track down a bug. The more conceptually difficult or design-dependent a task is, the more likely engineers are to keep it for themselves or work through it collaboratively with AI rather than hand it off entirely.

This pattern has important implications: even as AI capabilities expand, the human role remains central. The shift is from writing code to reviewing, directing, and validating AI-generated code. As one of our engineers put it: "I'm primarily using AI in cases where I know what the answer should be or should look like. I developed that ability by doing software engineering 'the hard way.'"
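Knowing what the answer should look like can be made concrete by writing the expected results down before reading the generated code. In this sketch, an engineer's known answers are used to check two drafts of a function that should remove duplicates while preserving order. The task, the drafts, and the `failing_cases` helper are hypothetical.

```python
# Known answers written by the engineer (hypothetical task: dedupe, keep order).
KNOWN_ANSWERS = [
    ([], []),
    (["a", "a"], ["a"]),
    (["b", "a", "b"], ["b", "a"]),
]


def failing_cases(candidate, cases):
    """Return (input, expected, actual) for every case the candidate gets wrong."""
    failures = []
    for given, expected in cases:
        actual = candidate(list(given))  # pass a copy so cases are not mutated
        if actual != expected:
            failures.append((given, expected, actual))
    return failures


def draft_one(items):
    # Looks plausible, but sorting discards the original order.
    return sorted(set(items))


def draft_two(items):
    # Dict keys are unique and keep insertion order.
    return list(dict.fromkeys(items))


print(len(failing_cases(draft_one, KNOWN_ANSWERS)))  # 1
print(len(failing_cases(draft_two, KNOWN_ANSWERS)))  # 0
```

Only the third case exposes the first draft's flaw, and knowing to include that case is the kind of judgment the engineer brings.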

Trend 5: Agentic coding expands to new surfaces and users

The earliest wave of agentic coding focused on helping professional software engineers work faster within familiar environments. In 2026, agentic coding is poised to expand into contexts and use cases that traditional development tools could not reach, from legacy languages to new form factors that democratize access beyond traditional developers.

Predictions

  • Language barriers disappear: Support expands to less common and legacy languages like COBOL and Fortran, as well as domain-specific languages, enabling maintenance of legacy systems and removing adoption barriers for specialized use cases.
  • Coding democratizes beyond engineering: New form factors and interfaces open up agentic coding to non-traditional developers in fields like cybersecurity, operations, design, and data science. Tools like Cowork, designed to let non-developers automate file and task management, signal that this shift is already underway.

Everyone becomes more full-stack

Analysis of how different teams use AI reveals a consistent pattern: people use it to augment their core expertise while expanding into adjacent domains. Security teams use it to analyze unfamiliar code. Research teams use it to build frontend visualizations of their data. Non-technical employees use it to debug network issues or analyze data.

This expansion challenges the long-held assumption that serious development work can only happen in an IDE or that only professional engineers with specialized tools can use code to solve problems. The barrier that separates "people who code" from "people who don't" is becoming more permeable.