Foreword: From assistance to collaboration

In 2025, coding agents moved from experimental tools to production systems that ship real features to real customers. Engineering teams discovered that AI can now handle entire implementation workflows: writing tests, debugging failures, generating documentation, and navigating increasingly complex codebases.

In 2026, we predict these gains will extend far beyond incremental improvements to existing tools or models. We expect single agents to give way to coordinated teams of agents. Tasks that once took hours or days may be completed with minimal human intervention. And engineers who wrote every line of code only a few years ago will increasingly orchestrate long-running systems of agents that handle implementation details, freeing those engineers to focus on architecture and strategy.

Yet a critical nuance has emerged from studying how developers actually work with AI: this transformation is fundamentally collaborative. Research from our Societal Impacts team reveals that while developers use AI in roughly 60% of their work, they report being able to "fully delegate" only 0-20% of tasks. AI serves as a constant collaborator, but using it effectively requires thoughtful setup and prompting, active supervision, validation, and human judgment, especially for high-stakes work.

Drawing on our experience working with customers, this report identifies eight trends we predict will define agentic coding in 2026. These predictions fall into three categories: foundation trends that we believe will reshape how development work happens, capability trends that we expect will expand what agents can accomplish, and impact trends that we anticipate will affect business outcomes and organizational structures.

These predictions reflect what we're seeing with customers today, not certainties about tomorrow. We offer them as a framework for thinking about the year ahead, knowing the future will surprise us.

Taken together, these trends illustrate a widening gap between early adopters and late movers. Organizations that learn to scale human oversight without creating bottlenecks are better positioned to maintain quality while moving faster. Teams that master agent coordination across the software development lifecycle today can ship features in hours instead of days. Companies that extend agentic coding beyond engineering teams to less technical roles stand to unlock productivity gains across the entire organization.

The patterns emerging in 2026 suggest that software development is evolving toward a model in which human expertise focuses on defining the problems worth solving, while AI handles the tactical work of implementation.

Let's dive in.