Foundation trends: The tectonic shift

Trend 1: The software development lifecycle changes dramatically

The way we interact with computers is undergoing one of its most significant changes since the graphical user interface. From machine code to assembly to C to modern high-level languages, each abstraction layer reduced the gap between human thought and machine execution.

The most recent step in this evolution is human-machine conversation. In 2025, agentic AI changed how many developers write code. 2026 is poised to be the year when the systemic effects of this shift reconfigure the software development lifecycle (SDLC) and reshape software engineering roles.

Software development lifecycle: Before and after agentic coding tools

Step | Traditional SDLC (Weeks-Months per cycle) | Agentic SDLC (Hours-Days per cycle)
-----|-------------------------------------------|------------------------------------------
1    | Requirements and planning (Days-Weeks)    | Express intent (Minutes)
2    | System design (Weeks)                     | Agent understands (Seconds)
3    | Implementation and coding (Weeks-Months)  | Agent implements (Minutes)
4    | Testing and QA (Days-Weeks)               | Agent tests + docs (Minutes)
5    | Code review (Days)                        | Human review (Minutes-Hours)
6    | Deploy and release (Days)                 | Deploy and ship (Minutes)
7    | Monitoring and observability (Ongoing)    | Monitoring and observability (Continuous)
8    | Feedback and iteration (Continuous)       | Learn and iterate (Ongoing)

Key differences

Traditional SDLC         | Agentic SDLC
-------------------------|-----------------------------
Sequential handoffs      | Fluid agent flow
Human codes everything   | Human guides, agent executes
Docs as afterthought     | Docs generated inline
Manual incident response | Agent-assisted remediation

Traditional SDLC stages remain, but agent-driven implementation, automated testing, and inline documentation collapse cycle time from weeks to hours. Monitoring feeds directly back into rapid iteration.
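One way to picture this cycle is as a feedback loop in which test failures and review comments go straight back to the agent, and monitoring findings become the next round of intent. The following is a minimal sketch under that assumption. Every function name, the slugify task, and the three-attempt limit are hypothetical, and the stubs stand in for a real agent, test suite, reviewer, and monitoring system. Documentation and deployment are left out for brevity.

```python
from typing import Callable

# All names and behaviors below are hypothetical stand-ins.
Candidate = Callable[[str], str]


def agent_implement(intent: str, feedback: list[str]) -> Candidate:
    """Stub agent: ignores the intent text and fixes its draft after feedback."""
    if feedback:
        return lambda s: s.lower().replace(" ", "-")
    return lambda s: s.replace(" ", "-")


def run_tests(candidate: Candidate) -> list[str]:
    """Return failure messages; an empty list means the tests passed."""
    passed = candidate("Hello World") == "hello-world"
    return [] if passed else ["expected lowercase output"]


def human_review(candidate: Candidate) -> list[str]:
    """Stub reviewer that approves whatever reaches it."""
    return []


def monitor(candidate: Candidate) -> list[str]:
    """Stub production check that probes an input the tests did not cover."""
    return [] if candidate("a  b") == "a-b" else ["collapse repeated spaces"]


def run_cycle(intent: str, max_attempts: int = 3) -> tuple[int, list[str]]:
    """Return the attempts used and the intents for the next cycle."""
    feedback: list[str] = []
    for attempt in range(1, max_attempts + 1):
        candidate = agent_implement(intent, feedback)
        # Human review runs only once the automated tests pass.
        problems = run_tests(candidate) or human_review(candidate)
        if not problems:
            return attempt, monitor(candidate)
        feedback.extend(problems)
    raise RuntimeError("attempt limit reached; hand the task to an engineer")


attempts, next_intents = run_cycle("slugify page titles")
print(attempts, next_intents)  # 2 ['collapse repeated spaces']
```

Placing the tests ahead of the review step reserves human attention for candidates that already pass the mechanical checks, and the attempt limit keeps a stuck agent from looping indefinitely.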

Predictions

  • Evolution of abstraction: Most of the tactical work of writing, debugging, and maintaining code shifts to AI while engineers focus on higher-level work like architecture, system design, and strategic decisions about what to build.
  • Engineering role transformation: Building software used to mean writing code above all, although software engineering roles always involved many other skills. Now, being a software engineer increasingly means orchestrating agents that write code, evaluating their output, providing strategic direction, and ensuring the system as a whole solves the right problems correctly.
  • From expedited onboarding to dynamic project staffing: Traditional timelines for onboarding to a new codebase or project will collapse from weeks to hours, changing how companies think about talent deployment and project resourcing.

The collaborative reality

Agents handle more of the implementation work, but engineers are not being replaced: they are becoming more "full-stack" in their capabilities. Our research shows engineers can now work effectively across frontend, backend, databases, and infrastructure, including areas where they may have previously lacked expertise, because AI fills in knowledge gaps while humans provide oversight and direction.

This capability expansion enables tighter feedback loops and faster learning. Tasks that once required weeks of cross-team coordination can become focused working sessions. Engineers describe using AI for tasks that are easily verifiable, well-defined, or repetitive, while keeping high-level design decisions and anything requiring organizational context or "taste" for themselves.
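That division of labor can be sketched as a simple routing rule. The criteria come from the paragraph above, but the field names, the sample tasks, and the choice to let the human-side criteria take precedence are assumptions made for illustration; in practice these are judgment calls rather than boolean flags.

```python
from dataclasses import dataclass


@dataclass(frozen=True)
class Task:
    """Hypothetical task record; the flags are assumed to be set by an engineer."""

    name: str
    verifiable: bool = False
    well_defined: bool = False
    repetitive: bool = False
    high_level_design: bool = False
    needs_context_or_taste: bool = False


def route(task: Task) -> str:
    # Assumption: design, context, and taste override any case for delegating.
    if task.high_level_design or task.needs_context_or_taste:
        return "human"
    if task.verifiable or task.well_defined or task.repetitive:
        return "agent"
    # Assumption: unclassified work stays with a human until it is scoped.
    return "human"


tasks = [
    Task("rename a config key across services", repetitive=True),
    Task("fix a failing unit test", verifiable=True),
    Task("choose service boundaries", well_defined=True, high_level_design=True),
]
routes = {task.name: route(task) for task in tasks}
for name, owner in routes.items():
    print(f"{owner}: {name}")
```

The third task is well-defined yet still stays with a human, because the design check runs first.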

Role transformation: From implementer to orchestrator

In 2026, the value of an engineer's contributions shifts to system architecture design, agent coordination, quality evaluation, and strategic problem decomposition. The primary human role in building software becomes orchestrating AI agents that write code, evaluating their output, providing strategic direction, and ensuring the system solves the right problems for the right stakeholders. Engineers who master orchestration can shepherd multiple features through development simultaneously, applying their judgment across a broader scope than hands-on implementation allowed.
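Shepherding several features at once might look like a fan-out followed by triage: agent runs proceed concurrently, and the engineer sorts the results into work that is ready for review and work that needs another pass. This is a minimal sketch, assuming a hypothetical `agent_build` stub with hard-coded outcomes in place of a real agent call; the feature names and the concurrency cap are also illustrative.

```python
import asyncio

# Hypothetical features mapped to assumed outcomes of their automated checks.
FEATURES = {"csv-export": True, "audit-log": False, "dark-mode": True}


async def agent_build(feature: str) -> tuple[str, bool]:
    """Stub agent run: waits briefly, then reports whether checks passed."""
    await asyncio.sleep(0.01)
    return feature, FEATURES[feature]


async def orchestrate(
    features: list[str], max_parallel: int = 2
) -> tuple[list[str], list[str]]:
    # The semaphore caps how many agent runs are in flight at once.
    limit = asyncio.Semaphore(max_parallel)

    async def run(feature: str) -> tuple[str, bool]:
        async with limit:
            return await agent_build(feature)

    # gather returns results in input order, regardless of completion order.
    results = await asyncio.gather(*(run(f) for f in features))
    review = [name for name, passed in results if passed]
    rework = [name for name, passed in results if not passed]
    return review, rework


review, rework = asyncio.run(orchestrate(list(FEATURES)))
print(review)  # ['csv-export', 'dark-mode']
print(rework)  # ['audit-log']
```

The cap reflects an assumption that agent output is useful only at the rate an engineer can evaluate it.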

Onboarding revolution

In 2025, the traditional timeline for onboarding to a new codebase or project began to collapse from weeks to hours. In 2026, we expect organizations to learn how to use this capability to its fullest, changing how they think about talent deployment and project resourcing.

One manifestation we envision is dynamic "surge" staffing: businesses will be able to move engineers on demand onto tasks that require deep codebase knowledge. Organizations can bring in specialists for specific challenges and shift resources between projects without the traditional productivity dip.
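A rough back-of-the-envelope model suggests why shorter onboarding matters most for short assignments. The symbols and numbers here are illustrative assumptions, not measurements: let $T$ be the assignment length and $R$ the ramp-up time, both in working days, and assume an engineer contributes nothing during ramp-up and works at full capacity afterward. The productive fraction $p$ of the assignment is then:

$$
p = \max\left(0,\; 1 - \frac{R}{T}\right)
$$

$$
\begin{aligned}
T = 20:&\quad R = 10 \Rightarrow p = 0.5, \qquad R = 0.5 \Rightarrow p = 0.975 \\
T = 5:&\quad R = 10 \Rightarrow p = 0, \qquad\;\;\; R = 0.5 \Rightarrow p = 0.9
\end{aligned}
$$

Under these assumed figures, a one-week assignment yields nothing when ramp-up takes two weeks but is mostly productive when ramp-up takes half a day.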