5 min read

Impact trends: What agents may change in 2026

Trend 6: Productivity gains reshape software development economics

Organizations that integrate agents thoughtfully into their software development lifecycle will see timelines compress, changing which projects are viable and how quickly they can respond to market opportunities.

Predictions

  • Three multipliers drive acceleration: Agent capabilities, orchestration improvements, and better use of human experience each amplify the others, so they compound into step-function improvements rather than linear gains.
  • Timeline compression changes project viability: Development that once took weeks now takes days, making previously unviable projects feasible and enabling organizations to respond to market opportunities more quickly.
  • Economics of software development shift: Total cost of ownership decreases as agents augment engineer capacity and project timelines shorten, while faster time to value improves return on investment.
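
A toy model helps show how these three predictions connect. The sketch below assumes that "compounding" can be modeled as multiplying the three gains rather than adding them, and that a project is viable once its value exceeds its labor cost. Every number (the 50% gains, the 20-day baseline, the daily cost, the project value) and every function name is hypothetical, chosen only for illustration.

```python
from math import prod


def additive_speedup(gains):
    """Speedup if the gains are independent and simply add up."""
    return 1 + sum(gains)


def compound_speedup(gains):
    """Speedup if each gain amplifies the others (assumed multiplicative)."""
    return prod(1 + g for g in gains)


def is_viable(days, daily_cost, value):
    """Hypothetical viability rule: value must exceed labor cost."""
    return value > days * daily_cost


# Hypothetical inputs: agents, orchestration, use of human experience.
gains = [0.5, 0.5, 0.5]
baseline_days, daily_cost, value = 20, 1_000, 7_000

scenarios = {
    "baseline": 1.0,
    "additive": additive_speedup(gains),  # 2.5x
    "compound": compound_speedup(gains),  # 3.375x
}

for name, speedup in scenarios.items():
    days = baseline_days / speedup
    print(f"{name}: {days:.1f} days, viable={is_viable(days, daily_cost, value)}")
# baseline: 20.0 days, viable=False
# additive: 8.0 days, viable=False
# compound: 5.9 days, viable=True
```

In this model the speedup itself changes smoothly. The step comes from the viability threshold: a project delivers nothing until its cost drops below its value, and then it becomes worth building.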

Productivity through output volume, not just speed

Internal research at Anthropic reveals a clear productivity pattern: engineers report a net decrease in time spent per task category, but a much larger net increase in output volume. This suggests that AI raises productivity mainly through greater output (more features shipped, more bugs fixed, more experiments run) rather than by simply doing the same work faster.
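
One way to make "mainly through output" concrete is to define throughput as output divided by time and split its change into a volume part and a time part. The sketch below uses a logarithmic decomposition, which is a choice made here and not the method of the research. The 10% drop in time, the 50% rise in output, and the function name are hypothetical values, not figures from the study.

```python
from math import log


def decompose_throughput(time_ratio, output_ratio):
    """Split a throughput change into volume and time contributions.

    Both ratios are "after / before". Since throughput = output / time,
    log(gain) = log(output_ratio) - log(time_ratio), so the shares sum to 1.
    Assumes the overall gain is not exactly 1 (log(1) would be zero).
    """
    gain = output_ratio / time_ratio
    volume_share = log(output_ratio) / log(gain)
    time_share = -log(time_ratio) / log(gain)
    return gain, volume_share, time_share


# Hypothetical: 10% less time in a task category, 50% more output.
gain, volume_share, time_share = decompose_throughput(0.9, 1.5)
print(f"throughput x{gain:.2f}: {volume_share:.0%} volume, {time_share:.0%} time")
# throughput x1.67: 79% volume, 21% time
```

Under these assumed inputs, a team that tracked only hours saved would miss most of the gain.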

Notably, about 27% of AI-assisted work consists of tasks that wouldn't have been done otherwise: scaling projects, building nice-to-have tools like interactive dashboards, and pursuing exploratory work that wouldn't be cost-effective if done manually. Engineers also report fixing more "papercuts" (minor issues whose fixes improve quality of life but are typically deprioritized) because AI makes addressing them feasible.
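
A rough back-of-the-envelope reading of the 27% figure shows how much extra work it implies. The symbols are introduced here for illustration: W is total AI-assisted work, W_new is the part that would not have been done otherwise, and W_old is the rest. It assumes all three are measured in the same unit.

$$
\frac{W_{\text{new}}}{W_{\text{old}}} = \frac{0.27\,W}{(1 - 0.27)\,W} = \frac{0.27}{0.73} \approx 0.37
$$

Under that assumption, for every 100 units of AI-assisted work that would have happened anyway, engineers take on roughly 37 additional units. The ratio applies only to AI-assisted work, not to all engineering work.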

Trend 7: Non-technical use cases expand across organizations

We anticipate that one of the most significant trends in 2026 will be steady growth in the use of agentic coding by functional and business-process teams, who will build their own solutions to the problems they face and improve the processes they use every day.

Predictions

  • Coding capabilities democratize beyond engineering: Non-technical teams across sales, marketing, legal, and operations gain the ability to automate workflows and build tools with little or no engineering intervention or coding expertise.
  • Domain experts implement solutions directly: The hands-on experts who understand a problem most deeply gain the confidence to use agents to start on solutions themselves, removing the bottleneck of filing a ticket and waiting for a development team.
  • Productivity gains extend across entire organizations: Problems not worth engineering time get solved, experimental workflows become trivial to attempt, and manual processes get automated.

Trend 8: Agentic coding strengthens security defenses but also aids attackers

Agentic coding is transforming security in two directions at once. As models become more powerful and better aligned, building security into products becomes easier: any engineer can now use AI to perform security reviews, hardening, and monitoring that previously required specialized expertise. But the same capabilities that help defenders can also help attackers scale their efforts.

Predictions

  • Security knowledge becomes democratized: With improved agents, any engineer can take on security engineering work, delivering in-depth security reviews, hardening, and monitoring. Engineers will still need to think carefully about security and consult specialists, but building hardened, secure applications will become easier.
  • Threat actors scale attacks: Agents will serve offensive uses as well as defensive ones. Because the technology is dual-use, it will become more important for engineers to build in security from the start.
  • Agentic cyber defense systems rise: Agentic systems automate detection and response at machine speed, matching the pace of autonomous threats.
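
The shape of machine-speed detection and response, with specialists kept in the loop, can be sketched in a few lines. A simple sliding-window rule stands in for the agent's judgment here; it is not a description of any real defense product. The class name, window size, threshold, and addresses are all hypothetical, and events are assumed to arrive in timestamp order.

```python
from collections import defaultdict, deque

WINDOW_SECONDS = 60  # hypothetical detection window
THRESHOLD = 5        # hypothetical failures allowed before acting


class LoginResponder:
    """Hypothetical responder: detect bursts, then block or escalate."""

    def __init__(self, protected_sources):
        self.protected = set(protected_sources)  # never blocked automatically
        self.failures = defaultdict(deque)       # source -> recent timestamps
        self.blocked = set()
        self.review_queue = []                   # cases for a human specialist

    def on_failed_login(self, source, timestamp):
        if source in self.blocked:
            return "already blocked"

        # Detect: keep only failures inside the sliding window.
        window = self.failures[source]
        window.append(timestamp)
        while timestamp - window[0] > WINDOW_SECONDS:
            window.popleft()
        if len(window) < THRESHOLD:
            return "observe"

        # Respond: reset the window, then act or hand off.
        window.clear()
        if source in self.protected:
            self.review_queue.append(source)
            return "escalate"
        self.blocked.add(source)
        return "block"


responder = LoginResponder(protected_sources={"10.0.0.2"})
actions = [responder.on_failed_login("203.0.113.7", t) for t in range(5)]
print(actions)  # ['observe', 'observe', 'observe', 'observe', 'block']
```

The design choice worth noting is the split: cheap, reversible actions happen immediately, while actions that could disrupt a critical system wait for a person.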

The balance favors prepared organizations. Teams that use agentic tools to bake security in from the start will be better positioned to defend against adversaries using the same technology.