Priorities for the year ahead

The eight trends poised to define agentic coding in 2026 all converge on a central theme: software development is shifting from writing code to orchestrating agents that write code, while maintaining the human judgment, oversight, and collaboration that ensure quality outcomes.

The research is clear: AI is a constant collaborator, but using it effectively requires active supervision and validation, especially in high-stakes work. Routine coding tasks can be delegated to AI, but humans still review the resulting code. The work is not "fully delegated"; it is highly collaborative. This distinction matters for how organizations approach AI adoption and how they think about the evolving role of engineers.

For organizations planning their 2026 priorities, four areas demand immediate attention:

  1. Mastering multi-agent coordination to handle complexity that single-agent systems cannot address
  2. Scaling human-agent oversight through AI-automated review systems that focus human attention where it matters most
  3. Extending agentic coding beyond engineering to empower domain experts across departments
  4. Embedding security architecture into agentic system design from the earliest stages
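
To make the second and fourth priorities concrete, here is a minimal sketch of one way automated review could decide how much human attention an agent-written change receives. It uses simple rule-based triage; the names (`Change`, `Route`, `route`), the path prefixes, and the 400-line threshold are all illustrative assumptions, not a prescribed design.

```python
from dataclasses import dataclass
from enum import Enum

# Assumption: illustrative values; a real team would choose its own.
SENSITIVE_PREFIXES = ("auth/", "payments/", "infra/")
LARGE_DIFF_LINES = 400


class Route(Enum):
    """Hypothetical destinations for an agent-written change."""
    RETURN_TO_AGENT = "return_to_agent"
    SECURITY_REVIEW = "security_review"
    FULL_REVIEW = "full_review"
    LIGHT_REVIEW = "light_review"


@dataclass(frozen=True)
class Change:
    """Hypothetical summary of a change after automated checks have run."""
    paths: tuple[str, ...]
    lines_changed: int
    checks_passed: bool   # tests and linters
    reviewer_flags: int   # issues raised by an automated AI reviewer


def route(change: Change) -> Route:
    # Failing checks go back to the agent before any human time is spent.
    if not change.checks_passed:
        return Route.RETURN_TO_AGENT
    # Sensitive paths get a security review regardless of diff size.
    if any(p.startswith(SENSITIVE_PREFIXES) for p in change.paths):
        return Route.SECURITY_REVIEW
    # Flagged or large changes get a full human review.
    if change.reviewer_flags > 0 or change.lines_changed > LARGE_DIFF_LINES:
        return Route.FULL_REVIEW
    # Routine changes still get a human look, just a lighter one.
    return Route.LIGHT_REVIEW


if __name__ == "__main__":
    small_auth_fix = Change(("auth/session.py",), 12, True, 0)
    print(route(small_auth_fix).value)  # prints "security_review"
```

In this sketch no route skips people entirely: every change that passes the automated checks still reaches a human, and the rules only decide how deep that review goes.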

Organizations that treat agentic coding as a strategic priority in 2026 will define what becomes possible, while those that treat it as an incremental productivity tool will discover they are competing in a game with new rules. Success depends on understanding that the goal isn't to remove humans from the loop; it's to make human expertise count where it matters most.